# Claude Tag Custom Gateway — Sample Implementation

**Sample code. Not maintained and not accepting contributions.** This
is a reference implementation of the gateway connection described in
the Claude Tag documentation under Federated cloud access, "Connect a
gateway". Federated cloud access is in public beta; an organization
Owner, or an admin with full Claude Tag management permission, connects
gateways in Claude Tag admin settings, with no Anthropic involvement.
This code is meant to be read, adapted, and reviewed against your own
security requirements before any production use. It is not a supported
product.

## What it does

Anthropic calls your registered endpoint directly, attaching a Claude Tag
identity token to each request in the `Authorization` header as a bearer
token. This gateway:

1. **Validates** every incoming token: the signature (ES256, against the
   published JWKS of the issuer the token names), an exact match against
   the accepted issuers, your registered audience, and the expiry.
   Anything that fails is rejected with a generic 401.
2. **Maps** the verified claims to a principal in your system, using a
   config file: an exact match on the token subject (preferred), an
   optional organization-wide mapping by subject prefix, or a
   `slack_channel_id`-based mapping shown as an alternative.
3. **Serves a discovery route** (`GET /list-services`) so the agent can
   learn at runtime what this gateway offers, which is one useful
   pattern for making a gateway discoverable to the model.
4. **Answers a readiness probe** at the root (`GET /` or `POST /`) that
   only confirms the caller's token is valid and maps to a principal.
5. **Proxies** requests to mapped downstream services
   (`/services/{name}/...`), injecting a downstream credential from an
   environment variable. The Claude Tag token itself is never forwarded
   downstream.
6. **Logs every authorization decision** as one JSON line with the
   verified subject, so you can read an agent's full subject from the
   log after its first request. Copy a subject into your config only if
   it starts with your organization's Subject prefix. The token itself
   is never logged.

## Layout

```
gateway/constants.py   Default issuer URL, discovery path, key age limit, algorithm allowlist, subject prefixes, control agent id
gateway/jwks.py        OIDC discovery -> jwks_uri -> key cache, refresh on unknown kid
gateway/auth.py        Accepted issuer list, bearer extraction, the four verify checks
gateway/mapping.py     Config-file claims -> principal -> allowed services
gateway/access_log.py  One JSON line per authorization decision, never the token
gateway/main.py        App factory, / readiness, /list-services, /services/{name}/{path} proxy
config.example.yaml    Example mapping config with deliberately fake IDs, plus the
                       reserved connection-check control subject
tests/                 Offline test harness with locally generated throwaway keys
```

## Quickstart

```bash
python3 -m venv .venv && .venv/bin/pip install -r requirements-dev.txt
.venv/bin/python -m pytest          # all tests run offline, no Anthropic dependency
cp config.example.yaml config.yaml  # then edit with your real values
.venv/bin/python -m uvicorn gateway.main:create_app --factory --port 8000
```

Or with Docker:

```bash
docker build -t claude-tag-gateway-sample .
docker run -p 8000:8000 \
  -v "$PWD/config.yaml:/app/config.yaml:ro" \
  -e EXAMPLE_API_TOKEN=... \
  claude-tag-gateway-sample
```

## How this maps to the documentation

Follow the "Connect a gateway" page with this code side by side.

### Step 1 — Choose your audience value

The audience is your gateway's public address: `https://` plus the host
name in lowercase, on the standard port, with no path, query string or
trailing slash, for example `https://gateway.example.com`. The console
accepts nothing else when you connect the gateway, and it is the exact
value every token's `aud` claim will carry. Put it in `config.yaml`
under `audience`. You register it yourself in Step 4; the console then
runs the connection check described under "The readiness route and
the connection check" below, unless you skip it with a recorded
reason. The console accepts only that address form whether or not you
skip the check.
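
To catch a malformed audience before you reach the console, you can
check its shape locally. This is a minimal sketch of the rules above,
not the console's validator: `is_valid_audience` is a hypothetical
helper.

```python
from urllib.parse import urlsplit


def is_valid_audience(value: str) -> bool:
    """Hypothetical helper: True only for https://<lowercase host>."""
    host = urlsplit(value).hostname  # lowercased, port and userinfo removed
    # Rebuilding the address from the host alone and comparing it with the
    # input rejects paths, queries, trailing slashes, uppercase letters,
    # and anything else beyond https:// plus the host name.
    return bool(host) and value == f"https://{host}"
```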

### Step 2 — Validate tokens at your endpoint

`gateway/auth.py` and `gateway/jwks.py` implement four of the five
checks the documentation lists; the fifth, the subject check, is Step 3:

- **Signature** — keys are fetched from the `jwks_uri` named in the
  discovery document at `<issuer>/.well-known/openid-configuration`,
  for each accepted issuer (by default only
  `https://identity.anthropic.com/agents`). The key set is chosen by the
  token's `iss` claim, so a key published by one issuer never verifies
  a token that names another. Only ES256 is accepted. On an unknown key
  id the key cache refreshes once before rejecting, which absorbs key
  rotation (the documentation's troubleshooting advice, implemented).
- **Issuer** — exactly one of the accepted issuers; see "Accepted
  issuers" below.
- **Audience** — the value you registered. On the wire the audience claim
  is a JSON array with one element, which is standard JWT; the code uses
  the library's audience check rather than comparing raw claim text, as
  the documentation recommends.
- **Expiry** — tokens live 10 minutes. The documentation allows up to
  60 seconds of clock skew; this sample grants none (`leeway=0` in
  `gateway/auth.py`), so keep the gateway's clock synchronized.
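
The key-selection part of the signature check can be sketched as
follows. All names here (`select_key`, `KeyCache`, `TokenRejected`, the
`fetch` callable) are hypothetical and are not the sample's own code.
The sketch only picks a key; a JWT library must still verify the
signature, audience, and expiry with it.

```python
import base64
import json
from collections.abc import Callable


class TokenRejected(Exception):
    """Hypothetical error the caller turns into a generic 401."""


def _segment(token: str, index: int) -> dict:
    """Decode one JWT segment WITHOUT verifying it."""
    try:
        part = token.split(".")[index]
        value = json.loads(base64.urlsafe_b64decode(part + "=" * (-len(part) % 4)))
    except (ValueError, IndexError) as exc:
        raise TokenRejected("malformed token") from exc
    if not isinstance(value, dict):
        raise TokenRejected("malformed token")
    return value


class KeyCache:
    """Hypothetical cache for one issuer; fetch() returns {kid: key}."""

    def __init__(self, fetch: Callable[[], dict]):
        self._fetch = fetch
        self._keys: dict = {}

    def get(self, kid: str):
        if kid not in self._keys:
            self._keys = self._fetch()  # refresh once to absorb rotation
        if kid not in self._keys:
            raise TokenRejected("unknown key id")
        return self._keys[kid]


def select_key(token: str, caches: dict[str, KeyCache]):
    """Hypothetical helper: choose the key that must verify this token."""
    header, claims = _segment(token, 0), _segment(token, 1)
    if header.get("alg") != "ES256":  # rejected before any key lookup
        raise TokenRejected("algorithm not allowed")
    iss, kid = claims.get("iss"), header.get("kid")
    if not isinstance(iss, str) or iss not in caches or not isinstance(kid, str):
        raise TokenRejected("unaccepted issuer or missing key id")
    return caches[iss].get(kid)  # only this issuer's keys are consulted
```

Reading `iss` before verification is safe here because it only narrows
the set of keys that may verify the token; it grants nothing by itself.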

The test suite (`tests/`) makes the documentation's verification list
runnable: it mints tokens with locally generated throwaway keys and
verifies that the gateway rejects wrong-audience, bad-signature, and
expired tokens (plus wrong issuer, `alg=none`, unknown key id, and
missing claims) and accepts a valid token against a local JWKS.
`tests/test_issuers.py`
covers the accepted issuer list: the default, one explicit issuer, two
issuers verified with their own keys, a token naming an issuer that is
not listed, and a token signed with another issuer's key. Everything
runs offline.

#### Accepted issuers

By default the gateway accepts tokens from
`https://identity.anthropic.com/agents` only. To accept a different
issuer, set the environment variable `CLAUDE_TAG_ISSUER`. To accept
several, set `CLAUDE_TAG_ISSUERS` to a comma-separated list of every
issuer to accept; it takes precedence over the singular variable.

Every entry must be an https URL with no trailing slash, and a token's
`iss` claim must equal an entry exactly. The gateway keeps a separate
key set per issuer, fetched from that issuer's own discovery document,
and refuses to start on a malformed list. With Docker, pass the variable
with `-e CLAUDE_TAG_ISSUERS=...` on the `docker run` line.
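
A minimal sketch of these rules, using a hypothetical
`accepted_issuers` helper called once at startup.

```python
import os
from collections.abc import Mapping
from urllib.parse import urlsplit

DEFAULT_ISSUER = "https://identity.anthropic.com/agents"


def accepted_issuers(env: Mapping[str, str] = os.environ) -> list[str]:
    """Hypothetical helper: resolve and validate the accepted issuer list."""
    if "CLAUDE_TAG_ISSUERS" in env:  # the plural variable takes precedence
        entries = env["CLAUDE_TAG_ISSUERS"].split(",")
    else:
        entries = [env.get("CLAUDE_TAG_ISSUER", DEFAULT_ISSUER)]
    for entry in entries:
        is_https = entry.startswith("https://") and urlsplit(entry).hostname
        if not is_https or entry.endswith("/"):
            # Raising at startup keeps a malformed list from being served.
            raise ValueError(f"invalid issuer entry: {entry!r}")
    return entries
```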

**Retired issuer.** Claude Tag tokens used to come from
`https://identity.anthropic.com/claude-tag`. That issuer is retired:
its discovery document and signing keys are no longer published.
Tokens from the current issuer are not affected. If you added the
retired issuer to `CLAUDE_TAG_ISSUERS` or `CLAUDE_TAG_ISSUER`, remove
it and restart the gateway.

### Step 3 — Map subjects to principals

The token subject identifies one agent:
`wimse://identity.anthropic.com/org/<YOUR_ORG_ID>/agent/<AGENT_ID>`.
The **Connect a gateway** dialog in Claude Tag admin settings shows your
organization's **Subject prefix**,
`wimse://identity.anthropic.com/org/<YOUR_ORG_ID>/agent/` (your
organization ID is the `org_` segment), and the **Control subject** the
connection check uses. The console does not list agent IDs (the `cagt_`
segment). Instead, this gateway's authorization log records the subject
of every request whose token verified, including requests it rejects as
unmapped, so you can read an agent's full subject there after its first
call. Copy a subject from the log only if it starts with your Subject
prefix. Choose a subject check in this order of preference:

1. **Pin the exact agent subjects** when your use case allows it. This
   is the default and the strongest check: put exact-match entries in
   `config.yaml` under `principals`. Add only subjects that start with
   your Subject prefix. Update an entry whenever its channel is
   recreated (see the caveat below).
2. **Otherwise, at minimum require your organization.** Either require
   your organization's prefix on `sub`, which is the opt-in
   `organization_principals` entry described below, or check `iss`
   together with the `tenant` claim (your organization ID). This sample
   does not implement the `tenant` check.
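
The two organization-level options can be sketched as predicates over
claims that have already passed signature verification. The function
names and `org_example` are hypothetical, and the `tenant` variant is
something you would add yourself, since the sample does not ship it.

```python
ISSUER = "https://identity.anthropic.com/agents"
ORG_ID = "org_example"  # hypothetical; use your own organization ID
SUBJECT_PREFIX = f"wimse://identity.anthropic.com/org/{ORG_ID}/agent/"


def in_org_by_prefix(claims: dict) -> bool:
    """Hypothetical check on `sub`; claims must already be verified."""
    # The trailing /agent/ stops org_example from matching org_example2.
    return claims.get("sub", "").startswith(SUBJECT_PREFIX)


def in_org_by_tenant(claims: dict) -> bool:
    """Hypothetical check on `iss` plus `tenant`; not part of the sample."""
    return claims.get("iss") == ISSUER and claims.get("tenant") == ORG_ID
```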

A mapping keyed on the token's `slack_channel_id` claim is also shown,
commented out, under `channel_principals`. A custom endpoint can
authorize on any claim because it verifies the full token itself, but a
channel mapping checks neither the agent nor the organization, so it is
the weakest option; prefer the subject checks above. The claim is present only when
Claude is acting in one Slack channel; a token for a workspace-wide
request has none, and that token matches no `channel_principals` entry.

If you do not know an agent's ID yet, its first request is rejected with
403 and the gateway logs the full subject (see "Authorization log"
below). Compare the subject with the Subject prefix in the **Connect a
gateway** dialog. Copy it into `config.yaml` only if it starts with that
prefix. The log can also show agents of other organizations, so never
add a subject with any other prefix. If you have already pinned subjects
from the log, check them the same way and remove any that do not match.
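
That comparison is easy to script. This sketch parses each log line as
JSON and keeps the string values that start with your Subject prefix;
`pinnable_subjects` is a hypothetical helper, so check it against your
gateway's actual log lines.

```python
import json
from collections.abc import Iterable


def pinnable_subjects(lines: Iterable[str], prefix: str) -> list[str]:
    """Hypothetical helper: logged subjects that start with your Subject prefix."""
    found = set()
    for line in lines:
        try:
            record = json.loads(line)
        except json.JSONDecodeError:
            continue  # skip non-JSON output that shares standard error
        if not isinstance(record, dict):
            continue
        for value in record.values():
            if isinstance(value, str) and value.startswith(prefix):
                found.add(value)
    return sorted(found)
```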

To give every agent in your organization the same access without
pinning each one, add an `organization_principals` entry keyed by your
organization's subject prefix,
`wimse://identity.anthropic.com/org/<YOUR_ORG_ID>/agent/`, which is
everything in your agents' subjects up to and including `/agent/` (shown
as "Subject prefix" where you register the gateway). The example config has
a commented-out entry. The prefix must be complete and end in
`/agent/`; the gateway refuses to start on any other value, so one
organization ID can never match another that merely starts with the
same characters. Exact pins take precedence over the organization entry,
so a pinned agent keeps its own services; the organization entry in turn
takes precedence over `channel_principals`. The reserved control agent
of the connection check is never matched by an organization entry, so it
cannot inherit your organization's services; keep its exact pin. A token
for an agent in any other organization does
not match the prefix and is rejected with 403, which is what the
connection check's wrong-subject probe verifies.
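
The precedence order and the startup check can be sketched as below,
assuming the three config sections are loaded as plain dictionaries.
`check_prefixes`, `resolve_principal`, and the regular expression are
hypothetical and are not copied from `gateway/mapping.py`.

```python
import re

CONTROL_AGENT_ID = "cagt_01YcVfxkQb6JRzqk5kF2tNLh"  # reserved control agent
# Assumed shape of a complete prefix: one organization segment, then /agent/.
PREFIX_FORM = re.compile(r"wimse://identity\.anthropic\.com/org/[^/]+/agent/")


def check_prefixes(org_principals: dict[str, str]) -> None:
    """Hypothetical startup check: refuse any incomplete prefix."""
    for prefix in org_principals:
        if not PREFIX_FORM.fullmatch(prefix):
            raise ValueError(f"incomplete subject prefix: {prefix!r}")


def resolve_principal(claims: dict, pins: dict, orgs: dict, channels: dict):
    """Hypothetical lookup on verified claims; None means reject with 403."""
    sub = claims["sub"]
    if sub in pins:  # 1. exact pins win
        return pins[sub]
    for prefix, principal in orgs.items():  # 2. organization prefix
        # The control agent never inherits the organization's principal.
        if sub.startswith(prefix) and sub != prefix + CONTROL_AGENT_ID:
            return principal
    # 3. channel mapping: ignores `sub`, and an absent claim matches nothing
    return channels.get(claims.get("slack_channel_id"))
```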

**Channel lifecycle caveat:** an agent's identity is tied to its
channel. Deleting and recreating a channel, even with the same name,
creates a new agent with a new subject, and pinned mappings stop
matching without any other warning. If that happens, read the new subject
from the authorization log (the recreated channel's first request is
logged as `unmapped_subject`), check that it starts with your Subject
prefix, and update `config.yaml`. An organization mapping keeps working
across recreation.

### Step 4 — Connect the gateway in the console and verify end to end

In Claude Tag admin settings (`claude.ai/admin-settings/claude-tag`),
open **Federated cloud access** and, in the **Gateways** section, click
**Connect a gateway**. Enter the address from Step 1 in **Gateway
address**, select the **This gateway checks that each token's subject
belongs to your organization** checkbox, and click **Run check and
connect**. Select that checkbox only if the gateway rejects every
subject outside your organization. This sample does so through
`principals` and `organization_principals`, provided you leave the
optional `channel_principals` mapping commented out (as the example
config ships it), because that mapping accepts a matching channel ID
from any organization. The check sends the two probe requests described
under "The readiness route and the connection check" below, and both
must get the expected answer.

Then add the gateway to an Access bundle attached to the scope of the
channels that should use it, and name the gateway in that scope's custom
instructions so Claude knows it exists, for example: "Internal APIs are
behind https://gateway.example.com. Call GET /list-services there to see
what is available." Anthropic does not review your configuration; the
connection check and your own verification are the safeguards.

To verify, start a new thread in a channel under that scope and ask
"@Claude call GET /list-services on https://gateway.example.com and
tell me what it returns", then confirm the authorization log shows an
accepted token whose subject mapped to the expected principal. Rejection
of wrong audiences, issuers, signatures and expired tokens is what the
test suite covers.

## The discovery route

Your gateway is most useful when the model can learn what it wraps and
how to use it. One useful pattern, served by this sample, is
`GET /list-services`, returning the services the calling agent's
principal may use. Name the gateway and the route in the custom
instructions of the scope whose bundle holds the gateway (Step 4 shows
an example line) so the agent reads it at runtime. An OpenAPI spec is an
equally valid shape.
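
The key property is that the response is filtered per principal. A
minimal sketch, where the service catalog, the response fields, and
`list_services` are all hypothetical rather than the sample's actual
response format:

```python
# Hypothetical catalog: service name -> description shown to the model.
SERVICES = {
    "example-api": "Read and update example records",
    "reports": "Download weekly reports",
}


def list_services(allowed_services: list[str]) -> dict:
    """Hypothetical response body listing only what this principal may use."""
    return {
        "services": [
            {"name": name, "description": SERVICES[name], "path": f"/services/{name}"}
            for name in sorted(allowed_services)
            if name in SERVICES  # skip names with no configured service
        ]
    }
```

A principal with `allowed_services: []` gets an empty list, so it learns
nothing about other services.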

## The readiness route and the connection check

`GET /` and `POST /` run the same token validation and principal mapping
as every other route and return `{"ok": true}` for a mapped agent, 403
for a valid token with no mapping, and 401 for any other token failure
(503 if the issuer's key set cannot be fetched). The request body is
ignored and nothing is forwarded. The route reveals nothing a caller
cannot already learn from `GET /list-services`, and it is not an unauthenticated
health check: a probe without a token gets 401.

The console's connection check (the code calls it the registration
test) posts to the gateway address with an empty body twice: once with a
token for a control agent in your organization, which must get 2xx, and
once with a token whose subject names another organization, which must
get 401 or 403. The readiness route answers both requests, but two
configuration points are also required:

- The audience is the gateway's https root URL, with no path or query
  string; the check sends its requests to that address itself. The
  console accepts only that address form, whether or not you skip the
  check; skipping is for a gateway not yet reachable from the internet,
  and then no check runs.
- Add a `principals` entry for the control subject, with
  `allowed_services: []`, so the control token maps to a principal
  without reaching any service. Use the **Control subject** shown in the
  **Connect a gateway** dialog: a reserved test agent, the same in every
  organization, under your organization's prefix,
  `wimse://identity.anthropic.com/org/<YOUR_ORG_ID>/agent/cagt_01YcVfxkQb6JRzqk5kF2tNLh`.
  The example config carries it with a placeholder organization ID, so
  replace that ID with yours. Without this entry the control token gets
  403 and the check reports that the gateway rejects everything. An
  `organization_principals` entry never matches the reserved control
  agent, so this exact pin is still required when you use one.
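
The pass condition of the two probes can be sketched for a local test
harness. This is not the console's code: `post` is a hypothetical
callable that sends an empty POST with the given bearer token and
returns the status code, and the messages are illustrative.

```python
from collections.abc import Callable


def connection_check(post: Callable[[str], int], control: str, foreign: str) -> list[str]:
    """Hypothetical model of the check; an empty list means it passes."""
    problems = []
    if not 200 <= post(control) < 300:
        # A missing `principals` entry for the control subject lands here.
        problems.append("control token was not accepted")
    if post(foreign) not in (401, 403):
        problems.append("token from another organization was not rejected")
    return problems
```

Both probes matter: the first fails a gateway that rejects everything,
and the second fails one that accepts everything.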

Passing the check registers the gateway; Claude uses it once it is in an
Access bundle attached to a channel's scope and that scope's custom
instructions name its address (Step 4).

## Authorization log

Every authorization decision writes one JSON line to standard error
through Python's `logging` module, logger name `gateway.access`.
Accepted requests log at INFO with the verified subject and principal;
rejections log at WARNING with one of these reasons:

- `invalid_token`: missing, malformed, or failed verification. No
  subject is logged, because an unverified token's claims cannot be
  trusted.
- `verification_unavailable`: the issuer's key set could not be fetched,
  so the response was 503.
- `unmapped_subject` (with the verified subject): no entry matches this
  agent.
- `organization_not_in_config` (with the verified subject): your control
  subject and `organization_principals` entries name other
  organizations.
- `service_not_allowed` (with the subject, principal, and service): this
  line follows the request's accepted line, because the token and
  mapping passed before the service check failed.

The token is never written. If your process already configures logging,
the gateway adds no handler of its own; its lines go through your
handlers, with the `gateway.access` logger set to INFO.

Pin a logged subject only if it starts with your Subject prefix,
whatever its reason. The reason only compares the subject with your
config, so it does not replace that check. Entries under `principals`
other than the control subject do not count as naming an organization.
While your control subject still holds the example's placeholder
organization ID, your own unmapped agents log
`organization_not_in_config`; replace that entry's subject with the
Control subject from the **Connect a gateway** dialog. With neither a
control subject nor an `organization_principals` entry, every unmapped
agent logs `unmapped_subject`.

## Security properties of this sample

- Fails closed everywhere: no token, bad token, unmapped agent, unknown
  service, or a missing downstream credential all reject the request.
- ES256 only; `alg=none` and algorithm-confusion attempts are rejected
  before key lookup.
- Signing keys are kept per issuer and chosen by the token's `iss`
  claim, which must exactly equal an accepted issuer; a token naming any
  other issuer is rejected before key lookup, and a token is never
  checked against another issuer's keys.
- An issuer's fetched signing keys are trusted for at most one hour
  after the last successful fetch (the key age limit,
  `MAX_KEY_AGE_SECONDS` in `gateway/constants.py`). After that the
  gateway answers 503 for that issuer's tokens until a fetch succeeds, so
  an issuer outage cannot keep a withdrawn key accepted indefinitely.
  The gateway fetches only when a request arrives, so one that has been
  idle for longer than the limit refetches on its next request and
  answers 503 if that fetch fails.
- Error responses are generic and never echo token contents, and the
  authorization log records subjects only from tokens that verified.
- FastAPI's interactive documentation and OpenAPI routes (`/docs`,
  `/redoc`, `/openapi.json`) are turned off, so the gateway does not
  publish its route list.
- Request headers are forwarded on an allowlist (`Accept`,
  `Accept-Language`, `Content-Type`) and the `Authorization` header is
  replaced with the downstream credential, so the Claude Tag token is
  never forwarded to downstream services. Caller-supplied trust context
  (`X-Forwarded-For`, `X-Real-IP`, `Forwarded`, and similar) is dropped
  too; it would otherwise arrive on the gateway's credentialed
  connection and let an authorized agent spoof its network identity to
  your services.
- The query string is forwarded as received, so repeated names, their
  order, and their encoding reach the service unchanged. Only characters
  a URL cannot carry are percent-encoded. The gateway does not read or
  check the query; validate it in your service.
- `/list-services` and `/services/{name}` answer directly, with or
  without a trailing slash. The gateway sends no redirect for a slash,
  because a redirect would name the address the gateway sees, which can
  differ from the address the agent called.
- Proxied path segments are decoded, checked for traversal (including
  multiply encoded forms), and re-encoded to one unambiguous encoding
  before the upstream URL is built. The check is deliberately
  conservative: it also rejects every character some class of upstream
  server is known to rewrite back into a traversal sequence, including
  ":" (stripped with the rest of an NTFS alternate data stream suffix
  on Windows/IIS-style servers). If a service you proxy legitimately
  uses ":" in paths (some APIs do, for example `resource:action`
  method names), remove `":"` from the rejection list in
  `sanitize_downstream_path` in `gateway/main.py` for your
  deployment; in exchange you accept the traversal risk on any upstream
  that strips a colon suffix, so only loosen this when no such server
  can sit behind the gateway.
- No secrets in config: downstream credentials come from environment
  variables named in the config, never values in it.
- Dependencies are pinned exactly in `requirements.txt`.
- All claim comparisons happen on signature-verified data via the JWT
  library, so no manual secret comparison exists in this code. If you add
  your own shared-secret check (for example an extra header), compare it
  with `hmac.compare_digest`, not `==`.
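
The header, path, and shared-secret points above can be sketched
together. The function names are hypothetical, and the rejected-character set is a
partial illustration, not the list in `sanitize_downstream_path`.

```python
import hmac
import os
from collections.abc import Mapping
from urllib.parse import quote, unquote

FORWARDED_HEADERS = {"accept", "accept-language", "content-type"}
REJECTED_CHARS = set("/\\:;\x00")  # illustrative and incomplete


def upstream_headers(incoming: Mapping[str, str], credential_env: str,
                     env: Mapping[str, str] = os.environ) -> dict[str, str]:
    """Hypothetical: keep allowlisted headers and swap in the credential."""
    credential = env.get(credential_env)
    if not credential:
        raise LookupError("downstream credential missing")  # fail closed
    headers = {k: v for k, v in incoming.items() if k.lower() in FORWARDED_HEADERS}
    headers["Authorization"] = credential
    return headers


def clean_path(raw: str) -> str:
    """Hypothetical: reject traversal, then re-encode each segment."""
    cleaned = []
    for segment in raw.split("/"):
        decoded = once = unquote(segment)
        while (again := unquote(decoded)) != decoded:  # undo multiple encoding
            decoded = again
        # Rejects empty segments, segments made only of dots and spaces,
        # and segments containing a rejected character.
        if not decoded.strip(". ") or REJECTED_CHARS & set(decoded):
            raise ValueError("path rejected")
        cleaned.append(quote(once, safe=""))
    return "/".join(cleaned)


def shared_secret_ok(supplied: str, expected: str) -> bool:
    """Hypothetical extra check, compared in a timing-safe way."""
    return hmac.compare_digest(supplied.encode(), expected.encode())
```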

## Accepted known limitations

Known gaps, deliberately accepted in this sample; review them against
your own requirements before any production use:

- The optional channel-based agent mapping does not check the agent's
  organization. The cross-organization barrier in this gateway is the
  subject check, a pin on your own organization in `sub` (an exact pin
  or an `organization_principals` entry); the audience check is not
  one, because tokens minted for another organization can carry your
  gateway's audience. A channel mapping bypasses that barrier, so prefer
  subject pins.
- The key-set URL named by the issuer's discovery document is fetched
  wherever it points (any HTTPS host); it is not pinned to the
  issuer's own host.
- An issuer emptying its published key set does not take effect at
  once: previously fetched keys keep verifying tokens until they reach
  the key age limit above, and then that issuer's tokens get 503 until
  it publishes a usable key.
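
The last limitation follows from how the key age limit works. A minimal
sketch, assuming a hypothetical `AgedKeys` cache in which an empty key
set is treated like a failed fetch; it is not the code in
`gateway/jwks.py`.

```python
import time
from collections.abc import Callable

MAX_KEY_AGE_SECONDS = 3600  # one hour


class KeysUnavailable(Exception):
    """Hypothetical error the caller turns into a 503."""


class AgedKeys:
    """Hypothetical per-issuer cache that fetches only when asked for keys."""

    def __init__(self, fetch: Callable[[], dict], clock: Callable[[], float] = time.monotonic):
        self._fetch, self._clock = fetch, clock
        self._keys: dict = {}
        self._fetched_at: float | None = None

    def _expired(self) -> bool:
        return (self._fetched_at is None
                or self._clock() - self._fetched_at > MAX_KEY_AGE_SECONDS)

    def current(self) -> dict:
        if self._expired():
            try:
                fresh = self._fetch()
            except OSError:  # assumed network failure type
                fresh = {}
            if fresh:  # assumption: an empty set never resets the age
                self._keys, self._fetched_at = fresh, self._clock()
        if self._expired():
            raise KeysUnavailable("no key set within the age limit")
        return self._keys
```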

## Before production

At minimum:

- Terminate TLS in front of the gateway.
- Add rate limiting.
- Ship the authorization log somewhere you can search it.
- Set the key age limit (`MAX_KEY_AGE_SECONDS` in
  `gateway/constants.py`) to suit your own risk: a shorter limit cuts
  how long a withdrawn key stays accepted while the issuer cannot be
  reached; a longer one keeps the gateway answering through a longer
  outage.
- Pin your container base image by digest.
- Consider hash-pinned dependency installs (`requirements.lock.txt` pins
  the full dependency tree with hashes:
  `pip install --require-hashes -r requirements.lock.txt`).
- Run your own security review.

The subject prefix (`wimse://`) is the Workload Identifier URI form
defined by the IETF WIMSE working group (draft-ietf-wimse-identifier);
it is a single named constant in
`gateway/constants.py`. The gateway checks that scheme, and a subject pin
matches the full identifier exactly, as that draft specifies. The
optional `organization_principals` mapping is a deliberate policy
exception to that: it matches one organization's complete prefix,
anchored at `/agent/`. The optional channel mapping in Step 3 does not
match the identifier at all.
